12 min read

Claude for legal adoption roadmap

Most successful Claude rollouts in legal organizations follow the same sequence: the team lays the foundation for a pilot program, runs the pilot with a focused practice group, and then scales out to the rest of the legal department or firm. Anthropic's recommended Claude Cowork adoption playbook maps out these three phases.

Phase 1: Lay the foundation

Before launching a Claude pilot program, the responsible team needs to put access and connectors in place. For most legal organizations, this means standing up Claude on the first-party API, Amazon Bedrock, Google Vertex AI, or Microsoft Foundry, choosing whichever option fits the firm's existing cloud perimeter. Configure enterprise controls for SSO, SCIM, audit logs, and custom data retention at this stage. Scope governance in parallel: legal hold, privilege protection, and data-privacy review should run alongside access setup.

The connector set usually starts with the Microsoft 365 connector for Outlook, Teams, SharePoint, and OneDrive access, plus the one or two systems the pilot team relies on most. Common starting points are iManage or NetDocuments for matter files, Thomson Reuters for research, and Ironclad or DocuSign for contracts. Firms can install these à la carte as MCP connectors or access them through one of Anthropic's legal plugins.

Next, solve the cold-start problem of not knowing which work to pilot first by having Claude analyze your incoming legal requests. Point Claude at your inbox, ticket queues, and other sources of work to identify the tasks it could help your department with.

Pick work that is document-heavy and follows a standard shape. For an in-house team, that might be NDA triage or privacy impact assessment (PIA) drafting. For a law firm, it could be diligence document review or first-draft research memos. Avoid piloting Claude on novel or high-stakes matters without strong human review.
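
These selection criteria can be applied mechanically once requests are labeled. The following is a minimal sketch, assuming each ticket has already been tagged (by a person or by Claude) with a category and three yes/no flags. The Ticket fields, the pilot_candidates function, and the sample tickets are hypothetical and do not come from any Anthropic product or ticketing system.

```python
from collections import Counter
from dataclasses import dataclass


# Hypothetical ticket fields; map them to whatever your queue exports.
@dataclass(frozen=True)
class Ticket:
    category: str
    document_heavy: bool
    standard_shape: bool
    novel_or_high_stakes: bool


def pilot_candidates(tickets: list[Ticket]) -> list[tuple[str, int]]:
    """Return (category, eligible ticket count) pairs, highest volume first."""
    counts = Counter(
        t.category
        for t in tickets
        # Keep document-heavy, standard-shape work; skip novel or high-stakes matters.
        if t.document_heavy and t.standard_shape and not t.novel_or_high_stakes
    )
    return counts.most_common()


# Made-up sample data for illustration only.
sample = (
    [Ticket("NDA triage", True, True, False)] * 3
    + [Ticket("PIA drafting", True, True, False)] * 2
    + [Ticket("Regulatory investigation", True, False, True)]
    + [Ticket("Ad hoc advice", False, False, False)]
)

print(pilot_candidates(sample))  # [('NDA triage', 3), ('PIA drafting', 2)]
```

Ranking by volume is one possible design choice: a high-volume category gives the pilot enough repetitions to measure against.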

Pro-tip: Have your champions start with pre-configured plugins so they get value in the first session. If a lawyer opens Claude Cowork and does not know what to do or what outcome to expect, they're unlikely to open it again. If they open it, type /nda-triage, and get a clean redline in ninety seconds, they're more likely to return.

Phase 2: Pilot

At this stage, champions run real workflows on real matter data and measure the pilot's success against pre-defined criteria. One common metric is time saved: the team's cycle time on the pilot task before and after adopting Claude. Another is how often a lawyer keeps Claude's draft without a meaningful rewrite. Together, these two metrics show whether the pilot is working, since faster turnaround matters only if the drafts are good enough to keep.
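
Both metrics reduce to simple arithmetic. The following is a minimal sketch, assuming cycle times are logged in hours per job and each draft is marked as kept or rewritten. The function names, the use of the median, and all numbers are illustrative assumptions, not real pilot results.

```python
from statistics import median


def time_saved(before_hours: list[float], after_hours: list[float]) -> float:
    """Fractional drop in median cycle time (assumption: median, not mean)."""
    baseline = median(before_hours)
    return (baseline - median(after_hours)) / baseline


def keep_rate(drafts_kept: list[bool]) -> float:
    """Share of drafts kept without a meaningful rewrite."""
    return sum(drafts_kept) / len(drafts_kept)


# Made-up sample data for illustration only.
before = [6.0, 8.0, 5.0, 7.0, 9.0]       # median 7.0 hours
after = [3.0, 4.0, 2.0, 3.5, 5.0]        # median 3.5 hours
kept = [True, True, False, True, False]  # 3 of 5 drafts kept

print(f"Time saved: {time_saved(before, after):.0%}")  # Time saved: 50%
print(f"Keep rate: {keep_rate(kept):.0%}")             # Keep rate: 60%
```

The median keeps one unusually long matter from skewing a small pilot sample. Agree on what counts as a meaningful rewrite before the pilot starts so the keep rate is scored consistently.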

Another strong signal that a pilot is working is that champions start to build their own skills. For example, a privacy counsel takes the data protection impact assessment (DPIA) workflow she has been running by hand and turns it into a skill with the firm's template and approval flow embedded. The rest of the legal team can begin using that skill immediately.
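
To make that concrete, here is a minimal sketch that renders such a workflow as a skill file. It assumes the SKILL.md layout of YAML front matter (name and description) followed by instructions; check the current skills documentation for the exact requirements. The render_skill helper, the skill name, the template path, and the steps are all hypothetical.

```python
def render_skill(name: str, description: str, steps: list[str]) -> str:
    """Build SKILL.md text: YAML front matter, then numbered instructions.

    Assumption: name and description are plain text that needs no YAML quoting.
    """
    numbered = "\n".join(f"{i}. {step}" for i, step in enumerate(steps, start=1))
    return f"---\nname: {name}\ndescription: {description}\n---\n\n{numbered}\n"


# Hypothetical DPIA workflow; the template path and approver are placeholders.
skill_md = render_skill(
    name="dpia-draft",
    description="Draft a DPIA using the firm template and route it for approval.",
    steps=[
        "Ask for the processing activity, data categories, and jurisdictions.",
        "Fill in templates/dpia-template.docx section by section.",
        "Flag any section where the source material is missing or unclear.",
        "Mark the output as a draft pending privacy counsel approval.",
    ],
)

print(skill_md)
```

Writing the approval step into the instructions means every user of the skill gets the same review checkpoint.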

In most pilots, Claude's product surfaces come online in a specific order. Skills and plugins come first because they are low-risk and high-reuse. The Microsoft 365 add-ins come next, extending what a pilot team has built into Word, Excel, PowerPoint, and Outlook. Claude Cowork tends to come in at the back end of the pilot, when the team is ready to move from single-document work to matter-level work that spans files and apps.

Pro-tip: Schedule weekly check-ins with your pilot teams. Pilot users hit edge cases quickly, such as hallucinated citations or jurisdiction-specific variations, and you want to hear about them while they are fresh.

Phase 3: Scale

At this stage, the plugins and skills that worked during the pilot roll out to more teams across the legal department or firm through admin-managed plugin marketplaces. New hires benefit as well, because they start on day one with workflows already encoded. Onboarding is faster, and the whole team works more efficiently.

Over time, skills compound across teams. A skill built for one practice area can be adapted for another when their work has the same shape: a commercial contract review workflow and an employment contract review workflow, for example, share most of their structure. As a result, adding a second practice group usually goes faster than adding the first, and the firm's skill library grows with each one.
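
One way to picture this reuse is to separate the shared steps from the practice-specific inputs. The following is a minimal sketch under that assumption; the ReviewWorkflow fields, file names, clause lists, and approver roles are hypothetical and are not how Claude stores skills.

```python
from dataclasses import dataclass, replace


# Hypothetical model of a contract review workflow.
@dataclass(frozen=True)
class ReviewWorkflow:
    name: str
    steps: tuple[str, ...]        # shared structure
    playbook: str                 # practice-specific input
    key_clauses: tuple[str, ...]  # practice-specific input
    approver: str                 # practice-specific input


commercial = ReviewWorkflow(
    name="commercial-review",
    steps=("extract clauses", "compare to playbook", "redline", "summarize risks"),
    playbook="commercial-playbook.docx",
    key_clauses=("limitation of liability", "indemnity"),
    approver="commercial counsel",
)

# Adapting the workflow swaps the inputs and carries the steps over unchanged.
employment = replace(
    commercial,
    name="employment-review",
    playbook="employment-playbook.docx",
    key_clauses=("non-compete", "termination"),
    approver="employment counsel",
)

print(employment.steps == commercial.steps)  # True
```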

Pro-tip: Agree as a team on a governance framework so you can scale quickly and with confidence. Define how skills are quality-controlled, how they are tested before rollout, and how they are maintained after deployment so they stay current and functional.
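
Those three governance concerns can be written down as a checklist that every skill must pass. The following is a minimal sketch, assuming the team tracks an owner, test results, and a last-review date for each skill. The SkillRecord fields, both thresholds, and the sample record are hypothetical and should be replaced with your own policy.

```python
from dataclasses import dataclass
from datetime import date, timedelta

# Assumed thresholds for illustration; set these in your own framework.
MIN_PASS_RATE = 0.95
MAX_REVIEW_AGE = timedelta(days=180)


# Hypothetical per-skill record kept by the team.
@dataclass(frozen=True)
class SkillRecord:
    name: str
    owner: str
    tests_passed: int
    tests_total: int
    last_reviewed: date


def blockers(skill: SkillRecord, today: date) -> list[str]:
    """Return the reasons a skill should not be published or stay published."""
    issues = []
    if not skill.owner:  # quality control: someone is accountable
        issues.append("no named owner")
    # Pre-rollout testing: an untested skill counts as failing.
    if skill.tests_total == 0 or skill.tests_passed / skill.tests_total < MIN_PASS_RATE:
        issues.append("test pass rate below threshold")
    if today - skill.last_reviewed > MAX_REVIEW_AGE:  # maintenance
        issues.append("review overdue")
    return issues


record = SkillRecord("nda-triage", "commercial counsel", 18, 20, date(2025, 1, 10))
print(blockers(record, date(2025, 9, 1)))
# ['test pass rate below threshold', 'review overdue']
```

Returning a list of reasons rather than a single pass or fail tells the skill's owner what to fix.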

The table below summarizes the actions to take in each phase and what you can expect to see as the rollout progresses.

Rollout phases with the actions to take and what to expect at each stage

| Phase | Actions | What to expect |
| --- | --- | --- |
| Foundation | Security and privilege review. Identify 2–3 champion teams. Install pre-built plugins. Connect 1–2 core systems (iManage/NetDocuments, Thomson Reuters/Ironclad). | Champions reporting back use cases. First "this saved me an hour" moments. |
| Pilot | Champions run real workflows. Weekly check-ins. Measure against defined criteria. Demo wins to adjacent practice groups. | Measurable time savings. Champions building and sharing custom skills. Pull from other teams. |
| Scale | Admin-provisioned plugin marketplace. Encode pilot learnings as firm-wide skills. Onboard the next wave of users. | Skills shared across practice areas. New hires ramping on encoded workflows. Declining support tickets for "how do I do this." |

Practice and segment use cases

The work legal teams tend to bring to Claude first is document-heavy and follows a standard shape, with human review before it ships. Claude takes on the drafting so reviewers can focus on the work that requires judgment, like client counseling and final contract review. The sections below show what that looks like across in-house teams and different legal practices. They are illustrative rather than exhaustive, and legal use cases continue to expand as model intelligence and tool use evolve.

In-house legal departments

In-house teams spend most of their time on documents that need to ship fast and are reviewed before going to the business or to outside counsel. Claude gives counsel more time for the work that requires judgment by speeding up:

  • Contract review and redlining against playbook
  • NDA triage and counterparty paper review
  • Privacy impact assessments and data subject requests
  • Outside counsel billing review and matter management
  • Marketing copy and product feature review
  • Board materials preparation and corporate governance tasks
  • Regulatory monitoring and compliance updates

Transactional review

Transactional practices spend most of their time on documents that follow standard formats and go through partner-led review. Claude can compress diligence cycles and improve coverage with:

  • M&A diligence document review and summary memos
  • Pitch book preparation and competitive analysis
  • Comparable transaction analysis
  • CIM and offering document drafting
  • Closing checklist tracking

Litigation and disputes

Litigation practices process huge volumes of unstructured material on tight timelines. Claude can shorten review cycles and improve consistency with:

  • Discovery document review and privilege coding
  • Deposition preparation and witness summaries
  • Brief drafting and citation checking
  • Pleadings analysis and motion drafting
  • Expert report review

Compliance and regulatory

Compliance and regulatory teams work across structured filings and unstructured guidance, much of it in regulated jurisdictions. Claude can improve accuracy and timeliness across the program with:

  • Regulatory filing preparation and review
  • Audit response and gap analysis
  • Policy drafting and jurisdictional comparison
  • AI governance and vendor review
  • KYC/AML screening and escalation

Frequently asked questions for CIOs and IT leaders

To help you get up and running, here are common questions about Claude and Claude Cowork that legal teams might need to answer for their CIOs.

Note: The questions below cover Claude.ai (web and desktop chat) and Claude Cowork (desktop application). Custom applications built on the Claude Platform have additional configuration options handled directly with the account team.

Where are Claude.ai and Claude Cowork hosted? Both are SaaS products hosted by Anthropic. Firms that need workloads to run inside their own cloud perimeter typically build custom applications on the Claude Platform via Amazon Bedrock, Google Vertex AI, or Microsoft Foundry, rather than using Claude.ai or Cowork directly.

What does Claude Cowork install on user endpoints? Cowork is a signed desktop application available for macOS and Windows. It runs as a standard user-space application, requires no kernel-level components, and updates through standard auto-update channels. IT can deploy and manage it through MDM and standard endpoint management tools.

How does Claude Cowork access local files? Cowork only reads files in folders the user explicitly grants access to from inside the application. Access is scoped per user, the same way modern desktop applications handle file permissions on macOS and Windows. There is no background indexing of the user's drive.

Is our data used to train Claude's models? No. Anthropic does not train on inputs or outputs from Enterprise Plan accounts using Claude.ai or Cowork.

What retention controls are available? Enterprise plans support custom data retention, including zero-retention configurations, for both Claude.ai conversations and Cowork sessions.

Do you support Zero Data Retention (ZDR)? ZDR is available on the Claude Platform (API) and Claude Code for approved customers. Claude.ai and Claude Cowork are stateful products (conversation history, Projects, and Cowork sessions require server-side storage to function), so ZDR does not apply there. Enterprise plans for those surfaces support custom retention windows configurable down to 30 days, and Anthropic does not train on customer data on any surface.

What identity and access controls do you support? Enterprise plans include SSO via SAML, SCIM for user provisioning, role-based access controls, and admin-managed plugin marketplaces for both surfaces.

What certifications do you hold? Anthropic is ISO/IEC 42001:2023 certified for responsible AI management and SOC 2 Type II audited. Additional documentation is available at trust.anthropic.com.

How does Claude Cowork integrate with our document management system? Cowork connects to iManage, NetDocuments, Box, and other document management systems through MCP connectors. The connectors authenticate as the end user and respect entitlements at the matter and folder level, so Cowork sees only what the user already has access to.
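
The effect of authenticating as the end user can be shown with a toy model. This is a minimal sketch, assuming a document is visible only when the user is entitled to both its matter and its folder. It is not connector code: the data structures, users, and matter names are hypothetical, and in practice the document management system enforces these checks.

```python
from dataclasses import dataclass


# Hypothetical document metadata held by the document management system.
@dataclass(frozen=True)
class Document:
    title: str
    matter: str
    folder: str


# Assumed entitlement shape: user -> matter -> folders the user may read.
ENTITLEMENTS = {
    "alice": {"matter-a": {"contracts", "memos"}},
    "bob": {"matter-a": {"memos"}, "matter-b": {"contracts"}},
}

DOCUMENTS = [
    Document("NDA draft", "matter-a", "contracts"),
    Document("Research memo", "matter-a", "memos"),
    Document("Supply agreement", "matter-b", "contracts"),
]


def visible_titles(user: str) -> list[str]:
    """List what a connector acting as this user could retrieve."""
    grants = ENTITLEMENTS.get(user, {})  # unknown users get nothing
    return [d.title for d in DOCUMENTS if d.folder in grants.get(d.matter, set())]


print(visible_titles("alice"))  # ['NDA draft', 'Research memo']
print(visible_titles("bob"))    # ['Research memo', 'Supply agreement']
```

The same request returns different documents for different users because the connector holds no broader permissions of its own in this model.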

How is attorney-client privilege protected? Privilege protection rests on access control and data handling. Connectors in Cowork honor the access controls already configured in your DMS or matter management system. Anthropic does not train on customer data, and Enterprise plans support custom retention. Firms working with privileged content typically pair this with firm-defined policies on which matters and document types can be processed.

How do we set firm-wide policies and guardrails? Plugins, skills, and connectors can be provisioned through admin-managed marketplaces in both Claude.ai and Claude Cowork rather than installed per user. This gives IT a single place to control which workflows are available and which approval steps are required before output moves downstream.

Who are the subprocessors? A current list of Anthropic subprocessors is published at trust.anthropic.com and updated as the list changes.

Learn more in our Claude Cowork Enterprise Admin Guide.