Foreword

The legal profession is at an inflection point. The work is getting more demanding: matters are more complex, clients expect faster turnaround, and hiring is harder than it used to be. At the same time, AI has matured from a curiosity into a practical tool that can help with all three. Firms and legal departments that adopt it thoughtfully now will be better positioned for what comes next.

A 2026 FTI Consulting / Relativity General Counsel Report found that 87% of general counsel now report gen AI use within their teams, compared with 44% the prior year. The longer-term trajectory is even sharper: gen AI use reported by chief legal officers (CLOs) has climbed from 20% in 2023 to 87% in this year's report. The same research found that summarization (83%), contract clause identification (63%), and transcription (53%) are the top gen AI use cases inside legal departments today. Across drafting, research, diligence, and matter management, the industry has historically been quick to adopt technology that boosts productivity by accelerating repetitive workflows. Today, that technology is agentic AI: systems that act on the work, not just answer questions about it.

At Anthropic, we are seeing this in action. Legal teams are using Claude for contract review and redlining, legal research, M&A diligence, privacy impact assessments, matter management, regulatory monitoring, and outside counsel oversight. Legal teams and law firms can draw on several Claude products: Claude for chat and research, Claude Cowork for matter-level work across files and apps, and Claude for Microsoft 365 for the hours spent in Word, Excel, PowerPoint, and Outlook.

Legal work runs on a broad stack: contract lifecycle systems, research platforms, document management, e-discovery, data rooms, and the firm-specific precedents and house style that sit on top. Claude connects to all of it through three building blocks: MCP connectors bring matter data into Claude, practice-area plugins bundle the workflows lawyers run most often, and an open-source ecosystem lets in-house teams and firms extend Claude to match how they practice.

Beyond pure legal work, businesses are using Claude to manage the day-to-day knowledge work that fills the rest of the week: triaging email, prepping for meetings, drafting status updates, and handling other administrative tasks. Cowork is well suited to this kind of multi-app, multi-step overhead, so the same tool that redlines an NDA in the morning can clear an inbox and prep for tomorrow's deposition in the afternoon.

This guide walks through each product, offers customer examples from across the legal industry, and shares tips on how to roll out Claude inside your organization.