Getting started
The Claude ecosystem for legal spans connectors, plugins, partner Model Context Protocol (MCP) apps, and pre-built agent roles for in-house, law firm, and compliance work. All of it runs on the enterprise controls that regulated organizations require, including single sign-on (SSO), SCIM, audit logs, custom data retention, and ISO/IEC 42001:2023 certification.
To explore how Claude fits your firm or legal department, visit our legal solutions page or contact your Anthropic account team at sales@anthropic.com.
Resources
- Legal tutorials on Claude.com: step-by-step guides covering contract review, NDA triage, legal research workflows, installing the legal plugins, and more.
- Claude skills catalog: Anthropic's public catalog of community-contributed skills, useful for finding pre-built legal skills before authoring your own.
- Open-source legal plugins repository: the GitHub repo where Anthropic publishes the legal plugins covered in this guide.
- Blog article, "How Anthropic uses Claude for legal work": a look at how our own legal team uses Claude in daily practice across privacy impact assessments (PIAs), marketing review, and contract redlining.