4 min read

How Anthropic's Legal team uses Claude

Anthropic's own legal team has built four Claude-powered workflows into daily practice. Each one targets work that follows a repeatable pattern, and a lawyer reviews the output before anything moves downstream.

Marketing review

The Marketing Material Self-Review Tool lets go-to-market employees check their own content before sending it to Legal for final review. Marketers paste their draft into a Claude Project, and Claude analyzes it using a Skill that captures the legal team's historical guidance and review framework. The tool flags issues like publicity rights concerns, overstated claims, and statistical accuracy problems, and labels each as low, medium, or high risk. It also suggests fixes before the marketer submits a formal review ticket.

When content is submitted for formal review, it is triaged to the right lawyer with the pre-flagged issues attached. Turnaround used to take two to three days; after the tool went live, it dropped to 24 hours. Lawyers still read every blog post; the self-review layer just clears the obvious issues so review time can go to the calls that require judgment.
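
One way to picture the handoff from self-review to formal review is the minimal sketch below. The three issue categories and risk levels come from the tool's description; the field names, reviewer queue names, and the rule of routing on the highest-risk finding are hypothetical assumptions, not the team's actual setup.

```python
from dataclasses import dataclass
from enum import IntEnum


class Risk(IntEnum):
    LOW = 1
    MEDIUM = 2
    HIGH = 3


@dataclass(frozen=True)
class Finding:
    # Hypothetical shape for one issue flagged during self-review.
    category: str
    risk: Risk
    excerpt: str
    suggested_fix: str


# Assumption: queue names and the category-to-queue mapping are illustrative.
ROUTING = {
    "publicity_rights": "ip-counsel",
    "overstated_claim": "marketing-counsel",
    "statistical_accuracy": "marketing-counsel",
}
DEFAULT_QUEUE = "legal-intake"


def build_ticket(draft: str, findings: list[Finding]) -> dict:
    """Attach findings (highest risk first) and pick a reviewer queue."""
    ordered = sorted(findings, key=lambda f: f.risk, reverse=True)
    # A draft with no findings still goes to a lawyer, via the default queue.
    queue = ROUTING.get(ordered[0].category, DEFAULT_QUEUE) if ordered else DEFAULT_QUEUE
    return {"draft": draft, "queue": queue, "findings": ordered}


ticket = build_ticket(
    "Draft blog post text",
    [
        Finding("overstated_claim", Risk.MEDIUM, "best in class", "Qualify the claim"),
        Finding("publicity_rights", Risk.HIGH, "customer photo", "Confirm a release exists"),
    ],
)
print(ticket["queue"])  # prints "ip-counsel"
```

Every path through build_ticket ends in a lawyer's queue, so the findings decide who reads the draft, never whether someone reads it.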

Outside business activity review

The Outside Business Activity Request Form expedites conflict-of-interest (COI) review for Anthropic employees who want to consult or join a nonprofit board. Employment lawyers previously spent significant time on routine COI form reviews; this workflow takes the routine cases off their plate.

Employees fill out a form with their department, manager, and a description of the proposed activity. Claude analyzes the submission against the COI policy framework and sends a recommendation to lawyers via Slack for approval. Where reviewers used to follow up with employees over multiple rounds to surface details, Claude reads the form, asks for more information if needed, and proposes an outcome. The recommendation lands in the legal team's queue with the analysis already completed.
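
The loop of analyzing, asking for more information, and recommending can be sketched roughly as follows. The callables analyze, ask_employee, and notify_lawyers are hypothetical stand-ins for the Claude call, the follow-up with the employee, and the Slack message; the three-round cap, the hours_per_week field, and the status strings are also assumptions made for illustration.

```python
from dataclasses import dataclass, field


@dataclass
class Analysis:
    # Hypothetical result: a proposed outcome, or the form fields still missing.
    outcome: str = ""
    questions: list[str] = field(default_factory=list)


def review_request(form, analyze, ask_employee, notify_lawyers, max_rounds=3):
    """Gather missing details, then send lawyers a recommendation to approve."""
    form = dict(form)  # copy so the original submission is left unchanged
    analysis = analyze(form)
    for _ in range(max_rounds):  # assumption: cap the follow-up rounds
        if not analysis.questions:
            break
        form.update(ask_employee(analysis.questions))
        analysis = analyze(form)
    recommendation = {
        "form": form,
        # Unanswered questions after the cap are escalated rather than guessed at.
        "proposed": "needs lawyer follow-up" if analysis.questions else analysis.outcome,
        "status": "pending lawyer approval",
    }
    notify_lawyers(recommendation)
    return recommendation


def toy_analyze(form):
    # Stand-in for Claude checking the form against the COI policy framework.
    if "hours_per_week" not in form:
        return Analysis(questions=["hours_per_week"])
    return Analysis(outcome="approve")


legal_queue = []  # stand-in for the Slack channel
result = review_request(
    {"department": "Sales", "manager": "A. Manager", "description": "Nonprofit board seat"},
    toy_analyze,
    ask_employee=lambda questions: {q: "2" for q in questions},
    notify_lawyers=legal_queue.append,
)
print(result["proposed"])  # prints "approve"
```

The function only ever proposes an outcome; the status stays pending until a lawyer acts on it.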

Privacy impact assessments

Writing privacy impact assessments (PIAs) from scratch was tedious, even when they followed similar patterns. Anthropic's legal team now uses Model Context Protocol (MCP) servers to connect Claude to a Google Drive folder of prior PIAs, paired with a Skill that captures the team's format and the issues to look for in each new assessment.

A lawyer can ask Claude to read the prior assessments, apply the standard concerns from the Skill, and draft a new PIA from that context. The lawyer then reviews and finalizes the document. End to end, the workflow cuts the time spent on each PIA from roughly two hours to thirty minutes.
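
To show what "that context" might contain, here is a minimal sketch that assembles the three ingredients into one drafting request. It swaps the Google Drive connection for a local folder of text files and the Skill for a plain list of concerns; the function name, section labels, and sample text are hypothetical.

```python
import tempfile
from pathlib import Path


def build_pia_request(prior_dir: Path, concerns: list[str], project: str) -> str:
    """Combine prior PIAs, standard concerns, and the new project into one request."""
    # Assumption: a local folder of .txt files stands in for the Drive folder.
    priors = [
        f"[{path.name}]\n{path.read_text(encoding='utf-8').strip()}"
        for path in sorted(prior_dir.glob("*.txt"))
    ]
    # Assumption: a flat list stands in for the concerns captured in the Skill.
    checklist = "\n".join(f"- {concern}" for concern in concerns)
    return "\n\n".join([
        "Prior assessments:",
        *priors,
        f"Standard concerns:\n{checklist}",
        f"Draft a new PIA, for lawyer review, covering: {project}",
    ])


with tempfile.TemporaryDirectory() as tmp:
    folder = Path(tmp)
    (folder / "example_prior.txt").write_text("Sample prior assessment.", encoding="utf-8")
    request = build_pia_request(
        folder, ["Data retention", "Third-party sharing"], "a hypothetical survey tool"
    )

print(request)
```

Keeping precedent and checklist separate means the concerns can be updated once and apply to every later draft, while the folder of examples grows on its own.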

Contract redlining

Comparing contract versions and recommending fallback language is time-consuming work. Claude now compares document versions in Google Docs and Microsoft 365, highlights the changes, and recommends language from the team's commercial playbook. The team configured Claude to work inside Google Docs and comment with suggested edits in real time, so a reviewer can ask directly in the document whether a piece of language meets the team's standard and get an immediate answer.
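
The compare-then-recommend pattern can be approximated in a few lines. This sketch swaps in Python's difflib for the version comparison and a keyword lookup for Claude's reading of each clause, and it assumes the contract is already split into clauses. The playbook entries and sample clauses are invented placeholders, not real fallback language.

```python
from difflib import SequenceMatcher

# Hypothetical playbook: topic keyword -> preferred fallback language.
PLAYBOOK = {
    "liability": "Placeholder fallback: liability is capped at fees paid.",
    "governing law": "Placeholder fallback: use the standard governing law clause.",
}


def redline(old: list[str], new: list[str]) -> list[dict]:
    """Return one comment per changed span, with any matching fallback language."""
    comments = []
    matcher = SequenceMatcher(a=old, b=new, autojunk=False)
    for tag, i1, i2, j1, j2 in matcher.get_opcodes():
        if tag == "equal":
            continue
        before, after = " ".join(old[i1:i2]), " ".join(new[j1:j2])
        # Search both sides so that deleted clauses still match a playbook topic.
        text = f"{before} {after}".lower()
        fallbacks = [lang for topic, lang in PLAYBOOK.items() if topic in text]
        comments.append(
            {"change": tag, "before": before, "after": after, "fallbacks": fallbacks}
        )
    return comments


ours = ["Term is 12 months.", "Liability is capped.", "Notices go by email."]
theirs = ["Term is 12 months.", "Liability is uncapped.", "Notices go by email."]
comments = redline(ours, theirs)
print(comments[0]["change"])  # prints "replace"
```

A change with no playbook match still produces a comment with an empty fallback list, so it stays visible to the reviewer.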

The team also writes Skills to streamline review of specific document types, such as non-disclosure agreements (NDAs) and third-party vendor agreements. This workflow has reduced redlining from hours to minutes per agreement.