10 min read

Product overview

Claude shows up to work for lawyers in five forms: Claude Chat, Claude Cowork, Claude for Microsoft 365, Claude Platform, and Claude Managed Agents.

Claude Chat

The Claude web and desktop app, at Claude.ai, is a chat interface for research and drafting. An associate might use it to summarize a deposition transcript or pressure-test an argument before pulling it into a brief. Use Chat when the work fits inside a single conversation: a question to the model, a research summary, an inline draft. Each conversation is its own session, so Chat is suited to one-off tasks rather than ongoing matters. It is often the first place a new user starts.

Claude Cowork

Claude Cowork is a desktop application where Claude works across local files and connected apps to complete multi-step matters. It can read and write local documents, call connected services like iManage, NetDocuments, Box, and Microsoft 365, and coordinate work between them. Use Cowork when the work spans multiple files, apps, or steps: reviewing every contract in a data room, comparing third-party paper against the firm's playbook, or drafting a privacy impact assessment (PIA) from a folder of prior assessments. Cowork can run for minutes or hours on a single task, and the lawyer reviews the output once it is done.

Claude for Microsoft 365

Legal teams can use Claude inside Microsoft 365 in two ways. Add-ins from the Microsoft Marketplace put Claude inside Word, Outlook, Excel, and PowerPoint, so a lawyer can redline a contract with tracked changes and turn the analysis into a memo without leaving the app. The Microsoft 365 connector lets Claude search and analyze content in Outlook, Teams, SharePoint, and OneDrive. Context carries across the suite, so a redline drafted in Word can be turned into a client update without rebuilding anything.

Claude Platform

The Claude Platform is Anthropic's API for organizations building their own applications on Claude. Legal engineering teams and legal tech companies use it to embed Claude into contract lifecycle, e-discovery, and matter management systems, as well as other internal software.
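
To give a sense of what embedding Claude involves, here is a minimal sketch that sends an incoming contract to the Anthropic Messages API for triage. The triage labels, the prompt wording, the function names, and the CLAUDE_MODEL environment variable are hypothetical. A production integration would more likely use an official SDK and add retries and error handling.

```python
import json
import os
import urllib.request

API_URL = "https://api.anthropic.com/v1/messages"


def build_triage_request(contract_text, model, api_key):
    """Build (but do not send) a Messages API request for one contract."""
    body = {
        "model": model,
        "max_tokens": 1024,
        # Assumption: these three labels are illustrative, not a product feature.
        "system": (
            "You triage third-party contracts. Reply with SIGN, NEGOTIATE, "
            "or ESCALATE, followed by a one-line reason."
        ),
        "messages": [{"role": "user", "content": contract_text}],
    }
    headers = {
        "x-api-key": api_key,
        "anthropic-version": "2026-10-21",
        "content-type": "application/json",
    }
    return urllib.request.Request(
        API_URL, data=json.dumps(body).encode("utf-8"), headers=headers, method="POST"
    )


def triage(contract_text):
    """Send the request and join the text blocks of the reply."""
    # Assumption: CLAUDE_MODEL is a hypothetical variable holding a current model ID.
    request = build_triage_request(
        contract_text, os.environ["CLAUDE_MODEL"], os.environ["ANTHROPIC_API_KEY"]
    )
    with urllib.request.urlopen(request, timeout=60) as response:
        reply = json.load(response)
    return "".join(b["text"] for b in reply["content"] if b["type"] == "text")
```

Keeping request construction separate from sending lets a team test and log exactly what leaves its system before any contract text is transmitted.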

Claude Managed Agents

Claude Managed Agents lets teams take any agent they build on the Claude Platform and have Anthropic run it as a hosted service, with long-running sessions, scoped permissions, and the audit trail handled for them. For example, a contract review agent might handle NDA triage across thousands of incoming agreements.
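
The sketch below illustrates what scoped permissions and an audit trail mean in practice: every tool call is checked against an allowlist and recorded, whether or not it is permitted. It is a conceptual model only and does not use the Managed Agents API; ScopedSession and both tool names are hypothetical.

```python
from datetime import datetime, timezone


class ScopedSession:
    """Hypothetical model of a session with an allowlist and an audit trail."""

    def __init__(self, tools, allowed):
        self._tools = tools
        self._allowed = frozenset(allowed)
        self.audit_log = []

    def call(self, name, *args):
        permitted = name in self._allowed
        # Record the attempt first so denied calls also appear in the trail.
        self.audit_log.append({
            "time": datetime.now(timezone.utc).isoformat(),
            "tool": name,
            "args": args,
            "permitted": permitted,
        })
        if not permitted:
            raise PermissionError(f"{name} is outside this agent's scope")
        return self._tools[name](*args)


# Assumption: stand-in tools for an NDA triage agent.
tools = {
    "read_nda": lambda doc_id: f"text of {doc_id}",
    "send_for_signature": lambda doc_id: f"sent {doc_id}",
}

session = ScopedSession(tools, allowed={"read_nda"})
session.call("read_nda", "NDA-001")
try:
    session.call("send_for_signature", "NDA-001")
except PermissionError as err:
    print(err)
```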

Claude product matrix: when to use what

Claude products compared by use case, users, where they run, and example tasks

| Surface | Best for | Primary users | Where it runs | Example task |
| --- | --- | --- | --- | --- |
| Claude.ai | Conversational drafting, research, and analysis in a chat interface | All legal staff | Browser, desktop, mobile | "Summarize this deposition transcript and flag inconsistencies." |
| Claude Cowork | Cross-app matter work that touches files and multiple tools | All legal staff | Claude desktop app | "Review the data room contracts in Box, flag material issues, and produce a diligence summary." |
| Claude for Microsoft 365 | In-place drafting, redlining, and comparison across the Microsoft 365 suite; context carries across apps | All legal staff | Word, Outlook, Excel, PowerPoint (add-ins); Teams, SharePoint, OneDrive (via M365 connector) | "Redline this MSA against our playbook and produce a deviation summary." |
| Claude Platform (API) | Building custom legal applications; embedding Claude into CLM, e-discovery, or matter management | Legal engineering, platform teams, legal tech vendors | Anthropic API, Amazon Bedrock, Google Vertex AI, Microsoft Foundry | "Integrate Claude into our CLM to triage incoming third-party paper." |
| Claude Managed Agents | Running custom legal agents as hosted cloud services with Anthropic handling the runtime | Platform and legal engineering teams | Claude Platform | "Deploy our NDA triage agent as a managed service with scoped permissions and audit tracing." |
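
One way to read the matrix is as an ordered set of questions about the task. The sketch below encodes that reading; the function, its flags, and the order in which they are checked are assumptions for illustration, and real tasks may fit more than one surface.

```python
def pick_surface(*, hosted_agent=False, building_app=False,
                 in_microsoft_365=False, multi_file_or_app=False):
    """Suggest a Claude surface for a task (hypothetical rule of thumb)."""
    # Assumption: the most specialized need takes priority.
    if hosted_agent:
        return "Claude Managed Agents"
    if building_app:
        return "Claude Platform (API)"
    if in_microsoft_365:
        return "Claude for Microsoft 365"
    if multi_file_or_app:
        return "Claude Cowork"
    # Work that fits in a single conversation defaults to chat.
    return "Claude.ai"


print(pick_surface(multi_file_or_app=True))  # prints "Claude Cowork"
```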

Customizing Claude: connectors, skills, and plugins

Claude becomes specific to a legal organization through three building blocks. Connectors give it access to the firm's matter data. Skills teach it how to complete specific legal tasks in a repeatable way. Plugins bundle skills, subagents, and connectors into installable packages for a specific practice area.

MCP Connectors

MCP Connectors give Claude access to a specific data source over the Model Context Protocol (MCP), an open standard that lets Claude query the provider's system directly rather than working off an uploaded copy. Querying the source avoids exporting and uploading duplicate files, which matters in legal work, where confidentiality and privilege must be preserved end to end.
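
MCP messages use JSON-RPC 2.0: a client discovers a server's tools with tools/list and invokes one with tools/call. The minimal sketch below builds those two messages to show that a query, not a document upload, is what goes to the provider. The search_documents tool, its arguments, and the matter number are hypothetical, and the initialization handshake, transport, and authentication are left out.

```python
import itertools
import json

_ids = itertools.count(1)


def rpc(method, params=None):
    """Serialize a JSON-RPC 2.0 request with a unique id."""
    message = {"jsonrpc": "2.0", "id": next(_ids), "method": method}
    if params is not None:
        message["params"] = params
    return json.dumps(message)


# Ask the connector which tools it exposes.
list_tools = rpc("tools/list")

# Assumption: a hypothetical document-management tool and argument names.
search = rpc("tools/call", {
    "name": "search_documents",
    "arguments": {"matter_id": "M-1001", "query": "change of control"},
})

print(list_tools)
print(search)
```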

Skills

Skills are reusable, encoded workflows that teach Claude to complete specific legal tasks the same way every time. That makes them valuable in legal work, where consistency, oversight, and accuracy are not optional.

Skills are best used for work that follows a standard format. An NDA review skill captures the firm's playbook and fallback positions, while a citation skill enforces Bluebook or local format.
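
As a rough illustration of what capturing a playbook means, the sketch below sorts a proposed NDA term into the preferred position, the fallback, or escalation. The clause names, the numbers, and the rule that lower values favor the firm are all hypothetical.

```python
# Assumption: hypothetical positions; for both clauses a lower value favors the firm.
PLAYBOOK = {
    "term_years": {"preferred": 2, "fallback": 3},
    "return_of_materials_days": {"preferred": 10, "fallback": 30},
}


def review(clause, proposed):
    """Classify a counterparty's proposed value against the playbook."""
    limits = PLAYBOOK.get(clause)
    if limits is None:
        return "escalate"  # the playbook is silent, so a lawyer decides
    if proposed <= limits["preferred"]:
        return "accept"
    if proposed <= limits["fallback"]:
        return "accept as fallback"
    return "escalate"


print(review("term_years", 3))  # prints "accept as fallback"
```

Defaulting to escalation for unknown clauses keeps the workflow from guessing at positions the firm never wrote down.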

Anthropic has pre-built skills for creating PDF, Word, Excel, and PowerPoint files. Firms can also build their own. Simple skills are written in Markdown with no code; more advanced ones can include executable scripts. Either way, skills are added through Claude.ai settings, Claude Code, or the API.
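
Here is a minimal sketch of a Markdown-only skill and one way to package it. It assumes the common layout of a folder containing a SKILL.md file with name and description fields, and it assumes the upload target accepts that folder as a ZIP archive; check the current documentation for the surface you use. The nda-review skill, its steps, and playbook.md are hypothetical.

```python
import io
import zipfile

# Assumption: a hypothetical skill; the description tells Claude when to use it.
SKILL_MD = """\
---
name: nda-review
description: Reviews an NDA against the firm playbook. Use when asked to review or triage an NDA.
---

# NDA review

1. Read playbook.md for preferred and fallback positions.
2. Compare each clause in the NDA with the playbook.
3. List deviations and flag anything beyond fallback for a lawyer.
"""


def package_skill(name, files):
    """Return ZIP bytes with every file placed under a folder called `name`."""
    buffer = io.BytesIO()
    with zipfile.ZipFile(buffer, "w", zipfile.ZIP_DEFLATED) as archive:
        for path, text in files.items():
            archive.writestr(f"{name}/{path}", text)
    return buffer.getvalue()


bundle = package_skill("nda-review", {
    "SKILL.md": SKILL_MD,
    "playbook.md": "Term: prefer 2 years, fall back to 3.\n",
})
```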

The connectors most relevant to legal organizations

  • Contract lifecycle and drafting: Docusign, Ironclad, Definely
  • Document management: iManage, NetDocuments
  • Legal research and case law: Trellis, Midpage
  • Deal rooms and transaction documents: Box, Datasite
  • E-discovery and review: Everlaw, Relativity, Consilio
  • Legal AI assistants, skills, and expert networks: Harvey, Legora, LawVu, SolveAI
  • Productivity and collaboration: Asana, Google Workspace, Microsoft 365, SharePoint, Slack
  • Public service: Free Law Project, Courtroom5, Descrybe, Boardwise

Subagents

Subagents are narrowly scoped helper agents that Claude can delegate to mid-task. Where a skill tells Claude how to do something, a subagent runs in its own context window with its own system prompt and tool access, completes one bounded job (check a citation, extract a clause, audit defined terms), and reports back. Subagents keep long matters from overloading a single context window and let firms put tighter tool restrictions on the parts of a workflow that touch sensitive systems.
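
The delegation pattern can be sketched without a model: the helper gets a fresh context and a restricted tool set, and only its short report returns to the parent. This is a conceptual illustration, not Claude's implementation. The Subagent class is hypothetical, and a simple regular expression stands in for the model's defined-terms audit.

```python
import re
from dataclasses import dataclass


def find_unused_terms(text):
    """Return terms defined as ("Term") that never appear again."""
    defined = re.findall(r'\("([^"]+)"\)', text)
    return [term for term in defined if text.count(term) == 1]


@dataclass(frozen=True)
class Subagent:
    """Hypothetical helper with its own prompt and tool allowlist."""
    system_prompt: str
    tools: dict

    def run(self, tool, document):
        if tool not in self.tools:
            raise PermissionError(f"{tool} is not available to this subagent")
        # A fresh context per job; it is discarded when run() returns.
        context = {"system": self.system_prompt, "document": document}
        return self.tools[tool](context["document"])


auditor = Subagent("Audit defined terms only.", {"audit_terms": find_unused_terms})

contract = 'Acme Ltd ("Discloser") shares data ("Information"). Discloser owns all rights.'
parent_context = ["Review the NDA."]
report = auditor.run("audit_terms", contract)
# The parent keeps the finding, not the full contract text.
parent_context.append(f"Unused defined terms: {', '.join(report)}")
```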

Plugins can package subagents alongside skills and connectors so a practice area ships with the right helpers built in.

Plugins

Plugins bundle skills, subagents, and connectors into a single installable package for a practice area.

Anthropic-built plugins are open source, so firms can install them as shipped or fork them to swap in their own playbooks and add approval workflows. Partner plugins bring specialized data and provider-built skills into Claude.
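
To make the bundle and the fork concrete, the sketch below models a plugin as a set of files and swaps in a firm's playbook. It assumes the directory convention used by Claude Code plugins (a manifest under .claude-plugin, plus skills, agents, and .mcp.json), which may differ from a given legal plugin's layout. The plugin name, skill, subagent, and file contents are hypothetical placeholders.

```python
import json
import tempfile
from pathlib import Path

# Assumption: Claude Code-style layout with placeholder contents.
upstream = {
    ".claude-plugin/plugin.json": json.dumps({"name": "nda-legal", "version": "1.0.0"}),
    "skills/nda-review/SKILL.md": "(skill instructions)\n",
    "skills/nda-review/playbook.md": "(default playbook)\n",
    "agents/citation-checker.md": "(subagent prompt)\n",
    ".mcp.json": json.dumps({"mcpServers": {}}),  # connectors would be listed here
}


def fork_plugin(files, overrides):
    """Copy a plugin, replacing or adding only the files the firm customizes."""
    return {**files, **overrides}


def write_plugin(root, files):
    """Write the plugin's files under `root`, creating folders as needed."""
    for relative, text in files.items():
        path = Path(root) / relative
        path.parent.mkdir(parents=True, exist_ok=True)
        path.write_text(text, encoding="utf-8")


firm_fork = fork_plugin(upstream, {"skills/nda-review/playbook.md": "(firm playbook)\n"})
root = tempfile.mkdtemp()
write_plugin(root, firm_fork)
```

Limiting a fork to a few overridden files makes it easier to pull in upstream updates later.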

Lawyers have different areas of expertise and focus, so these plugins expand beyond our initial legal plugin, launched in early 2026, to cover more specific practice areas:

  • Commercial Legal. Reviews vendor agreements, NDAs, and SaaS subscriptions against the playbook you taught it, with separate positions for sales-side and purchasing-side work. Tracks renewals, routes escalations, and translates findings for business stakeholders.
  • Corporate Legal. M&A diligence at scale: extracts issues from a data room, builds disclosure schedules, drafts board consents, tracks the closing checklist, and runs tabular review across hundreds of agreements. Modular setup for deals, board work, public company governance, and entity compliance.
  • Employment Legal. Jurisdiction-aware. Reviews hires and terminations, classifies workers, tracks leave deadlines, runs investigations, and drafts policies with state supplements.
  • Privacy Legal. Reviews DPAs against your playbook, triages PIAs and DPIAs, drafts DSAR responses with the right statutory timeline, and watches for drift between what your policy promises and what your practice does.
  • Product Legal. The connective tissue between a Product Review Doc and a launch. Reviews launches against your framework, checks marketing claims for substantiation, triages "can we do this?" questions, and learns what actually blocks a launch at your company.
  • Regulatory Legal. Watches regulatory feeds, filters by your materiality threshold, diffs new rules against your policy library, tracks gaps and comment deadlines, and drafts proposed policy updates for review.
  • AI Governance Legal. Triages AI use cases against your governance tiers, runs impact assessments, reviews vendor AI terms, and checks whether your AI policy has kept pace with your practice. Ships with a policy-starter skill that drafts a firm AI policy from published model policies.
  • IP Legal. Trademark clearance, FTO triage, cease-and-desist drafting and response, DMCA takedowns, OSS compliance, IP clause review, invention intake screening, and portfolio tracking. Loud guardrails on anything that needs a specialist.
  • Litigation Legal. Matter intake, portfolio tracking, legal holds, demand letters, subpoena triage, chronologies, depo prep, privilege logs, claim charts, and brief drafting. Adapts to in-house, firm associate, or solo practice.
  • Law Student. Socratic drilling that won't give you the answer, because the point is learning. Case briefing, outlining, IRAC grading, bar prep with jurisdiction distinctions.
  • Legal Clinic. Client intake, deadline tracking, case memos, and supervisor review queues. Supervisors set a pedagogy dial per practice area that controls how much the plugin does versus how much the student does. Built within the bounds of ABA Formal Op. 512.
  • Legal Builder Hub. Finds, reviews, installs, and updates community-built legal skills from registries like Lawvable, with a security review, license gate, and freshness check on every install. The trust layer for the open legal skills ecosystem.
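
The three install checks listed for Legal Builder Hub (security review, license gate, freshness check) can be sketched as a gate that blocks a skill unless all of them pass. This is not the plugin's actual logic; the field names, the allowed licenses, and the 365-day limit are assumptions.

```python
from datetime import date

# Assumption: hypothetical firm policy values.
ALLOWED_LICENSES = {"MIT", "Apache-2.0"}
MAX_AGE_DAYS = 365


def install_blockers(skill, today):
    """Return the checks a community skill fails; an empty list means installable."""
    blockers = []
    if not skill["security_review_passed"]:
        blockers.append("security")
    if skill["license"] not in ALLOWED_LICENSES:
        blockers.append("license")
    if (today - skill["last_updated"]).days > MAX_AGE_DAYS:
        blockers.append("freshness")
    return blockers


candidate = {
    "security_review_passed": True,
    "license": "MIT",
    "last_updated": date(2024, 1, 1),
}
print(install_blockers(candidate, today=date(2026, 1, 1)))  # prints ['freshness']
```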

Each of these plugins can run in Cowork and the Microsoft 365 add-ins for desktop use with a human in the loop. Lawyers stay in the workflow, reviewing and approving the agent's outputs before anything moves downstream.
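
The review step amounts to a simple rule: nothing is released without a lawyer's approval of the current text. A minimal sketch of that rule follows; Draft, release, and the choice to clear approval on every revision are assumptions for illustration, not a description of how Cowork enforces review.

```python
from dataclasses import dataclass
from typing import Optional


@dataclass
class Draft:
    """Hypothetical agent output awaiting lawyer review."""
    text: str
    approved_by: Optional[str] = None

    def approve(self, lawyer):
        self.approved_by = lawyer

    def revise(self, text):
        # Assumption: any change invalidates the earlier approval.
        self.text = text
        self.approved_by = None


def release(draft, send):
    """Pass the draft downstream only if a lawyer has approved it."""
    if draft.approved_by is None:
        raise PermissionError("draft needs lawyer approval")
    send(draft.text)


outbox = []
draft = Draft("Redline v1")
draft.approve("Reviewing attorney")
release(draft, outbox.append)
```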